---
title: Claude Haiku 5.5
url: https://platform.claude.com/docs/en/models/haiku-5-5/overview
description: "An overview of Claude Haiku 5.5: what it's for, model IDs on every platform, context window, output limits, pricing, availability, and the guides and resources for building with it."
---

**Latest.** Released October 7, 2026.

For high-volume, latency-sensitive tasks such as classification, extraction, and routing.

Model ID: `claude-haiku-5-5`

Context window: 1M tokens · Max output: 128K tokens · Input pricing: From $0.10 / MTok · Output pricing: From $0.50 / MTok

[Announcement](https://www.anthropic.com/claude-haiku-5-5) · [What’s new](https://platform.claude.com/docs/en/models/haiku-5-5/whats-new-haiku-5-5) · [Migration guide](https://platform.claude.com/docs/en/models/haiku-5-5/migration-guide)

## Overview

Claude Haiku 5.5 is built for high-volume, latency-sensitive work such as classification, routing, extraction, and subagent tasks. It supports adaptive thinking with the effort parameter, a 1M token context window, and up to 128K output tokens. It uses the newer tokenizer introduced with Claude Opus 4.7, so the same text counts as approximately 30 percent more tokens than on Claude Haiku 4.5. Its thinking blocks work only in the account that produced them or in an account linked to it.
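
The tokenizer change matters when you reuse token budgets measured on Claude Haiku 4.5. The following is a minimal sketch that scales an old count by the approximate 30 percent figure. It assumes the increase applies uniformly to all text, which real prompts may not follow, and the function name is hypothetical.

```python
# Assumption: a flat 30 percent increase; the real ratio varies with the text.
GROWTH_PERCENT = 30


def estimate_haiku_5_5_tokens(haiku_4_5_tokens: int) -> int:
    """Hypothetical helper: scale a Haiku 4.5 token count, rounding up."""
    # Integer arithmetic avoids floating-point error; adding 99 rounds up.
    return (haiku_4_5_tokens * (100 + GROWTH_PERCENT) + 99) // 100


print(estimate_haiku_5_5_tokens(80_000))  # 104000
```

Under this estimate, a prompt that measured 80,000 tokens on Claude Haiku 4.5 lands above the 100,000-token pricing threshold, so recount real prompts rather than relying on the ratio alone.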

For code changes, see the [migration guide](https://platform.claude.com/docs/en/models/haiku-5-5/migration-guide). For model IDs, pricing, and limits, see the [Claude Haiku 5.5 overview](https://platform.claude.com/docs/en/models/haiku-5-5/overview). For prompting guidance, see [Prompting Claude Haiku 5.5](https://platform.claude.com/docs/en/build-with-claude/prompt-engineering/prompting-claude-haiku-5-5).

[What’s new in Claude Haiku 5.5](https://platform.claude.com/docs/en/models/haiku-5-5/whats-new-haiku-5-5)

## How it compares

| Model | Context | Max output | Price / MTok | Latency | Thinking | Default effort | Knowledge cutoff |
| :---- | :---- | :---- | :---- | :---- | :---- | :---- | :---- |
| [Claude Fable 5.2](https://platform.claude.com/docs/en/models/fable-5-2/overview) | 1M | 128K | $8 / $40 | Moderate | Adaptive (always on) | `high` | Jun 2026 |
| [Claude Opus 5.6](https://platform.claude.com/docs/en/models/opus-5-6/overview) | 1M | 128K | $4 / $20 | Moderate | Adaptive (always on) | `medium` | Oct 2026 |
| [Claude Sonnet 5.6](https://platform.claude.com/docs/en/models/sonnet-5-6/overview) | 1M | 128K | $2 / $10 | Fast | Adaptive (always on) | `medium` | Oct 2026 |
| **Claude Haiku 5.5** (this model) | 1M | 128K | From $0.10 / $0.50 | Fastest | Adaptive | `medium` | Jun 2026 |

* **Context:** 1M tokens is roughly 555k words or 2.5M Unicode characters on the current tokenizer (introduced with Claude Opus 4.7). Earlier models fit about 750k words in 1M tokens, or roughly 150k words in 200K tokens.
* **Max output:** Synchronous Messages API limit. On the Message Batches API, Claude Opus 5.5, Claude Opus 5, Claude Sonnet 5.5, Claude Sonnet 5, Claude Haiku 5.5, Claude Opus 4.8, Claude Opus 4.7, Claude Opus 4.6, and Claude Sonnet 4.6 support up to 300K output tokens with the `output-300k-2026-03-24` beta header.
* **Price / MTok:** Base input / output price per million tokens. Batch API requests are 50% off. Prompt cache reads cost 10% of the base input price (2.5% on Claude Fable 5.2, Claude Mythos 5.2, Claude Fable 5.1, and Claude Mythos 5.1; 5% on Claude Opus 5.6, Claude Opus 5.5, Claude Sonnet 5.6, and Claude Sonnet 5.5). See [Pricing](https://platform.claude.com/docs/en/about-claude/pricing) for the full list.
* **Latency:** Comparative latency, relative to the current lineup, as published in the models overview. Actual latency depends on prompt length, output length, and thinking effort.
* **Thinking:** Adaptive thinking lets the model decide how much to think, steered by effort. Extended thinking is the manual `budget_tokens` mode on earlier models.
* **Default effort:** The effort parameter’s default on the Claude API. Models without a value don’t support the parameter.
* **Knowledge cutoff:** The reliable knowledge cutoff, meaning the date through which the model’s knowledge is most extensive and reliable.
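
The Price / MTok note can be applied to the table to derive batch and cache-read rates. This is a minimal sketch: the base prices and percentages come from this page, Claude Haiku 5.5 uses its lowest ("From") price, each discount is computed on its own rather than combined, and the dictionary and function names are hypothetical.

```python
from decimal import Decimal

# Model -> (input $/MTok, output $/MTok, cache-read share of the input price).
# Assumption: Claude Haiku 5.5 is shown at its lowest ("From") price.
BASE_PRICES = {
    "Claude Fable 5.2": (Decimal("8"), Decimal("40"), Decimal("0.025")),
    "Claude Opus 5.6": (Decimal("4"), Decimal("20"), Decimal("0.05")),
    "Claude Sonnet 5.6": (Decimal("2"), Decimal("10"), Decimal("0.05")),
    "Claude Haiku 5.5": (Decimal("0.10"), Decimal("0.50"), Decimal("0.10")),
}


def derived_prices(model: str) -> dict:
    """Hypothetical helper: batch and cache-read prices in $/MTok."""
    input_price, output_price, cache_share = BASE_PRICES[model]
    return {
        "batch_input": input_price / 2,  # Batch requests are 50% off.
        "batch_output": output_price / 2,
        "cache_read": input_price * cache_share,
    }


for name in BASE_PRICES:
    prices = derived_prices(name)
    print(name, {key: f"${value:.3f}" for key, value in prices.items()})
```

`Decimal` keeps fractional prices exact. The Claude Haiku 5.5 cache-read result, $0.01 / MTok, matches the Pricing table.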

## Specifications

### Model IDs

| Platform | Model ID |
| :---- | :---- |
| Claude API | `claude-haiku-5-5` |
| [Amazon Bedrock](https://platform.claude.com/docs/en/build-with-claude/claude-in-amazon-bedrock) | `anthropic.claude-haiku-5-5` |
| [Amazon Bedrock (bedrock-runtime)](https://platform.claude.com/docs/en/build-with-claude/claude-on-amazon-bedrock-legacy) | `global.anthropic.claude-haiku-5-5` |
| [Claude Models on Google Cloud (Google managed)](https://platform.claude.com/docs/en/build-with-claude/claude-models-on-google-cloud/google-managed) | `claude-haiku-5-5` |
| [Microsoft Foundry](https://platform.claude.com/docs/en/build-with-claude/claude-in-microsoft-foundry) | `claude-haiku-5-5` |
| [Claude Platform on AWS](https://platform.claude.com/docs/en/build-with-claude/claude-platform-on-aws) | `claude-haiku-5-5` |
| [Claude Models on Google Cloud (Anthropic managed)](https://platform.claude.com/docs/en/build-with-claude/claude-models-on-google-cloud/anthropic-managed) | `claude-haiku-5-5` |
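
If your application targets more than one platform, you can keep these IDs in one lookup. This is a minimal sketch: the model IDs come from the table, while the platform keys and the function name are hypothetical labels, not SDK identifiers.

```python
# The keys are hypothetical labels for this example; the values are the model IDs.
HAIKU_5_5_MODEL_IDS = {
    "claude_api": "claude-haiku-5-5",
    "bedrock": "anthropic.claude-haiku-5-5",
    "bedrock_runtime": "global.anthropic.claude-haiku-5-5",
    "google_cloud_google_managed": "claude-haiku-5-5",
    "microsoft_foundry": "claude-haiku-5-5",
    "claude_platform_on_aws": "claude-haiku-5-5",
    "google_cloud_anthropic_managed": "claude-haiku-5-5",
}


def model_id_for(platform: str) -> str:
    """Hypothetical helper: return the model ID, or fail on an unknown platform."""
    if platform not in HAIKU_5_5_MODEL_IDS:
        raise ValueError(f"Unknown platform: {platform!r}")
    return HAIKU_5_5_MODEL_IDS[platform]


print(model_id_for("bedrock_runtime"))  # global.anthropic.claude-haiku-5-5
```

Only the two Amazon Bedrock entries add a prefix. Raising an error for an unknown key avoids silently sending an unprefixed ID to Amazon Bedrock.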

### Pricing

| Feature | Value |
| :---- | :---- |
| Input | $0.10 / MTok for prompts up to 100,000 tokens; $0.50 / MTok for prompts over 100,000 tokens |
| Output | $0.50 / MTok for prompts up to 100,000 tokens; $2.50 / MTok for prompts over 100,000 tokens |
| [5m cache write](https://platform.claude.com/docs/en/build-with-claude/prompt-caching) | $0.125 / MTok for prompts up to 100,000 tokens; $0.625 / MTok for prompts over 100,000 tokens |
| [1h cache write](https://platform.claude.com/docs/en/build-with-claude/prompt-caching) | $0.20 / MTok for prompts up to 100,000 tokens; $1.00 / MTok for prompts over 100,000 tokens |
| [Cache read](https://platform.claude.com/docs/en/build-with-claude/prompt-caching) | $0.01 / MTok for prompts up to 100,000 tokens; $0.05 / MTok for prompts over 100,000 tokens |
| [Batch API](https://platform.claude.com/docs/en/build-with-claude/batch-processing) | 50% discount on input and output |

[Full price list](https://platform.claude.com/docs/en/about-claude/pricing)
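
Because the rate depends on prompt length, cost jumps at the 100,000-token threshold. The following is a minimal sketch of a per-request estimate using the input and output rates in the table. The function and parameter names are hypothetical, and prompt caching and the Batch API discount are left out.

```python
from decimal import Decimal

THRESHOLD = 100_000  # Prompts up to and including this size use the lower rates.

# Rates in $/MTok: (up to the threshold, over the threshold).
RATES = {
    "input": (Decimal("0.10"), Decimal("0.50")),
    "output": (Decimal("0.50"), Decimal("2.50")),
}


def estimate_cost(
    input_tokens: int,
    output_tokens: int,
) -> Decimal:
    """Hypothetical helper: estimated cost of one request in US dollars."""
    # Prompt length selects both the input rate and the output rate.
    tier = 1 if input_tokens > THRESHOLD else 0
    usage = {
        "input": input_tokens,
        "output": output_tokens,
    }
    total = sum(count * RATES[kind][tier] for kind, count in usage.items())
    return total / 1_000_000  # Convert from per-million-token rates.


print(f"${estimate_cost(100_000, 1_000):.4f}")  # $0.0105
print(f"${estimate_cost(100_001, 1_000):.4f}")  # $0.0525
```

Every higher rate in the table is five times the lower one, so one extra prompt token past the threshold raises the cost about fivefold.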

### Capabilities

| Feature | Value |
| :---- | :---- |
| [Context window](https://platform.claude.com/docs/en/build-with-claude/context-windows) | 1M tokens |
| Max output | 128K tokens |
| [Max output (Batch API, beta)](https://platform.claude.com/docs/en/build-with-claude/batch-processing#extended-output-beta) | 300K tokens |
| [Thinking](https://platform.claude.com/docs/en/build-with-claude/thinking) | Adaptive |
| [Default effort](https://platform.claude.com/docs/en/build-with-claude/effort) | `medium` |
| Comparative latency | Fastest |
| Input → output | Text and images → text |
| Reliable knowledge cutoff | Jun 2026 |
| Training data cutoff | Jun 2026 |
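
The two output limits depend on which API you call and whether the beta header is set. A minimal sketch of a client-side check follows, assuming 128K means 128,000 tokens, 300K means 300,000 tokens, and batch requests without the header keep the 128K limit. The function names are hypothetical.

```python
EXTENDED_OUTPUT_BETA = "output-300k-2026-03-24"
STANDARD_MAX_OUTPUT = 128_000  # Assumption: 128K means 128,000 tokens.
EXTENDED_MAX_OUTPUT = 300_000  # Assumption: 300K means 300,000 tokens.


def max_output_tokens(batch: bool, betas: tuple = ()) -> int:
    """Hypothetical helper: the output limit for a given request type."""
    # The extended limit needs both the Batch API and the beta header.
    if batch and EXTENDED_OUTPUT_BETA in betas:
        return EXTENDED_MAX_OUTPUT
    # Assumption: batch requests without the header keep the standard limit.
    return STANDARD_MAX_OUTPUT


def fits_output_limit(requested: int, batch: bool, betas: tuple = ()) -> bool:
    """Hypothetical helper: True if the requested output size is within the limit."""
    return 0 < requested <= max_output_tokens(batch, betas)


print(fits_output_limit(200_000, batch=False))  # False
print(fits_output_limit(200_000, batch=True, betas=(EXTENDED_OUTPUT_BETA,)))  # True
```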

### Availability

| Feature | Value |
| :---- | :---- |
| [Status](https://platform.claude.com/docs/en/about-claude/model-deprecations) | Active (latest) |
| Released | October 7, 2026 |
| Retirement | Not sooner than October 7, 2027 |
| Platforms | Claude API, [Amazon Bedrock](https://platform.claude.com/docs/en/build-with-claude/claude-in-amazon-bedrock), [Amazon Bedrock (bedrock-runtime)](https://platform.claude.com/docs/en/build-with-claude/claude-on-amazon-bedrock-legacy), [Claude Models on Google Cloud (Google managed)](https://platform.claude.com/docs/en/build-with-claude/claude-models-on-google-cloud/google-managed), [Microsoft Foundry](https://platform.claude.com/docs/en/build-with-claude/claude-in-microsoft-foundry), [Claude Platform on AWS](https://platform.claude.com/docs/en/build-with-claude/claude-platform-on-aws), [Claude Models on Google Cloud (Anthropic managed)](https://platform.claude.com/docs/en/build-with-claude/claude-models-on-google-cloud/anthropic-managed) |

## Good to know

* Adaptive thinking is on by default. Control thinking depth with the [effort parameter](https://platform.claude.com/docs/en/build-with-claude/effort).
* Omit the `temperature`, `top_p`, and `top_k` sampling parameters from your requests.
* On the [Message Batches API](https://platform.claude.com/docs/en/build-with-claude/batch-processing#extended-output-beta), Claude Haiku 5.5 supports up to 300K output tokens with the `output-300k-2026-03-24` beta header.
* The minimum cacheable prompt length is 512 tokens. See [Prompt caching](https://platform.claude.com/docs/en/build-with-claude/prompt-caching#cache-limitations).
* Query limits and capabilities programmatically with the [Models API](https://platform.claude.com/docs/en/api/models/list).
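
The thinking and sampling notes above can be sketched as a Messages API request body. This example only builds the JSON and doesn't send it. Placing effort under `output_config` is an assumption to confirm against the [effort parameter](https://platform.claude.com/docs/en/build-with-claude/effort) page, and the function name, prompt, and `max_tokens` value are hypothetical.

```python
import json
from typing import Optional

SAMPLING_PARAMS = {"temperature", "top_p", "top_k"}


def build_request(prompt: str, effort: Optional[str] = None, **extra) -> dict:
    """Hypothetical helper: a Messages API body for Claude Haiku 5.5."""
    # Fail early if code written for an older model still passes sampling parameters.
    found = SAMPLING_PARAMS & extra.keys()
    if found:
        raise ValueError(f"Omit these parameters: {sorted(found)}")

    body = {
        "model": "claude-haiku-5-5",
        "max_tokens": 1024,  # Hypothetical value for a short response.
        "messages": [{"role": "user", "content": prompt}],
        **extra,
    }
    # No thinking field is set because adaptive thinking is on by default.
    if effort is not None:
        # Assumption: effort is passed as output_config.effort.
        body["output_config"] = {"effort": effort}
    return body


request = build_request("Classify this ticket: I was charged twice.", effort="high")
print(json.dumps(request, indent=2))
```

Leaving `effort` unset omits the field, so the request falls back to the default of `medium`.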

## Resources

<CardGroup cols={3}>
  <Card title="Prompting Claude Haiku 5.5" icon="lightbulb" href="https://platform.claude.com/docs/en/build-with-claude/prompt-engineering/prompting-claude-haiku-5-5">
    Behavioral differences and prompting patterns specific to Claude Haiku 5.5.
  </Card>

  <Card title="Reduce latency" icon="lightning" href="https://platform.claude.com/docs/en/test-and-evaluate/strengthen-guardrails/reduce-latency">
    Choose a model and effort level, shape prompts, and stream output for faster responses.
  </Card>

  <Card title="Adaptive thinking" icon="brain" href="https://platform.claude.com/docs/en/build-with-claude/thinking/adaptive">
    Claude Haiku 5.5 determines when and how much to think. Steer depth with `effort`.
  </Card>

  <Card title="Context windows" icon="stack" href="https://platform.claude.com/docs/en/build-with-claude/context-windows">
    How the context window is counted and managed.
  </Card>
</CardGroup>

## Reference

<CardGroup cols={3}>
  <Card title="System prompt" icon="text" href="https://platform.claude.com/docs/en/release-notes/system-prompts/claude-haiku-5-5">
    The system prompt Claude Haiku 5.5 uses on claude.ai and the Claude apps.
  </Card>

  <Card title="System card" icon="file" href="https://www.anthropic.com/document/claude-haiku-5-5-system-card">
    Safety evaluations and deployment decisions for Claude Haiku 5.5.
  </Card>

  <Card title="Pricing" icon="coins" href="https://platform.claude.com/docs/en/about-claude/pricing">
    Full price list, including batch discounts and prompt caching rates.
  </Card>

  <Card title="Model IDs and versioning" icon="fingerprint" href="https://platform.claude.com/docs/en/about-claude/models/model-ids-and-versions">
    How model IDs, aliases, and pinned snapshots work.
  </Card>

  <Card title="Model deprecations" icon="clock" href="https://platform.claude.com/docs/en/about-claude/model-deprecations">
    Lifecycle status and retirement commitments for every Claude model.
  </Card>
</CardGroup>